# Construction Patterns

Methodological patterns for finding optimal constructions. No specific problem
answers.

## Spread vs cluster

For optimization problems over permutations/configurations: the **symmetric
choice (identity, diagonal, regular spacing) is often the worst case, not the
best**. The intuition "symmetric = optimal" fails when the objective rewards
_large substructures_ that symmetry prevents.

**When to suspect this**: The problem asks to maximize the size of something
(tiles, intervals, independent sets) subject to a one-per-row/one-per-column
constraint. The symmetric placement makes the forbidden region a contiguous
band, leaving only thin slivers. Spreading the forbidden positions leaves fat
windows.

**What to try**: Partition into √n groups, assign each group to a residue class
mod √n. Within a group, place in reverse order. This makes any contiguous block
of √n rows/columns have its forbidden positions spread across all residue
classes.
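
A minimal sketch of this layout, assuming n = k² is a perfect square, 0-based
indices, and that row group `a` takes column residue `a`. The names
`spread_permutation` and `windows_are_spread` are hypothetical.

```python
def spread_permutation(k):
    """Hypothetical helper: perm[r] is the forbidden column of row r = a*k + b.
    Group a uses columns congruent to a mod k, in decreasing order."""
    return [a + k * (k - 1 - b) for a in range(k) for b in range(k)]


def windows_are_spread(perm, k):
    """True if every k consecutive rows hit all k aligned column blocks,
    and every k consecutive columns hit all k aligned row blocks."""
    n = len(perm)
    inverse = [0] * n  # inverse[c] is the row whose forbidden column is c
    for r, c in enumerate(perm):
        inverse[c] = r
    return all(
        len({p[i] // k for i in range(s, s + k)}) == k
        for p in (perm, inverse)
        for s in range(n - k + 1)
    )


print(spread_permutation(3))                         # [6, 3, 0, 7, 4, 1, 8, 5, 2]
print(windows_are_spread(spread_permutation(3), 3))  # True
print(windows_are_spread(list(range(9)), 3))         # False (diagonal)
```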

## Moment curve for distinctness

When you need n objects in ℝ^k where "any k are independent" (or similar
genericity), the moment curve `(1, t, t², ..., t^{k-1})` at n distinct parameter
values gives this for free. Any k of the vectors form a Vandermonde matrix with
determinant `∏_{i<j} (t_j - t_i)`, which is nonzero for distinct parameters, so
those k vectors are linearly independent.
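
As a small sanity check, the sketch below builds the moment-curve vectors at
integer parameters (an assumption that keeps the arithmetic exact) and compares
every k×k determinant with the Vandermonde product. All function names are
hypothetical.

```python
from itertools import combinations
from math import prod


def moment_vector(t, k):
    """Hypothetical helper: the point (1, t, ..., t^(k-1)) on the curve."""
    return [t ** p for p in range(k)]


def det(rows):
    """Laplace expansion along the first row; fine for small matrices."""
    if len(rows) == 1:
        return rows[0][0]
    return sum(
        (-1) ** j * rows[0][j] * det([r[:j] + r[j + 1:] for r in rows[1:]])
        for j in range(len(rows))
    )


def vandermonde(ts):
    """Closed form: product of (t_j - t_i) over all i < j."""
    return prod(b - a for a, b in combinations(ts, 2))


def any_k_independent(ts, k):
    """True if every k-subset of the moment vectors has nonzero determinant."""
    return all(
        det([moment_vector(t, k) for t in sub]) != 0
        for sub in combinations(ts, k)
    )


print(det([moment_vector(t, 3) for t in (0, 1, 2)]), vandermonde((0, 1, 2)))  # 2 2
print(any_k_independent(range(6), 3))   # True
print(any_k_independent([0, 1, 1], 3))  # False (repeated parameter)
```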

**Rank-1 from vectors**: If you need matrices instead of vectors, rank-1
idempotents `A_i = v_i w_i^T` (projection onto `span(v_i)` along a complementary
hyperplane) turn vector genericity into commutator conditions. `[A_i, A_j] = 0`
iff a specific determinant vanishes.
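
The sketch below illustrates this for k = 3, assuming each `w` is the cross
product of two moment-curve vectors, so that `w^T v = det(u_1, u_2, v)`. The
helper names and the parameter values 0..3 are hypothetical choices.

```python
from fractions import Fraction


def dot(x, y):
    return sum(a * b for a, b in zip(x, y))


def cross(x, y):
    """Normal to span(x, y) in R^3; dot(cross(x, y), v) == det(x, y, v)."""
    return [x[1] * y[2] - x[2] * y[1],
            x[2] * y[0] - x[0] * y[2],
            x[0] * y[1] - x[1] * y[0]]


def idempotent(v, w):
    """Hypothetical helper: v w^T / (w^T v); requires w^T v != 0."""
    scale = Fraction(dot(w, v))
    return [[a * b / scale for b in w] for a in v]


def matmul(A, B):
    cols = list(zip(*B))
    return [[dot(row, col) for col in cols] for row in A]


def commute(A, B):
    return matmul(A, B) == matmul(B, A)


m = [[1, t, t * t] for t in range(4)]      # moment curve at t = 0, 1, 2, 3
A = idempotent(m[0], cross(m[1], m[2]))    # kernel contains m[1]
B = idempotent(m[1], cross(m[0], m[2]))    # kernel contains m[0]
C = idempotent(m[1], cross(m[2], m[3]))    # kernel misses m[0]

print(commute(A, B))  # True: both determinants vanish
print(commute(A, C))  # False: only one determinant vanishes
```

Genericity guarantees the normalizing determinant is nonzero, so a determinant
vanishes only when a vector was deliberately placed in the hyperplane.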

## When brute-force reveals √n

If brute-forcing n=2..8 gives a sequence that fits `an + b√n + c` better than
`an + b`, the optimal structure has √n-sized blocks. Look for a construction
parameterized by k where k=√n balances two competing costs (e.g., k things each
of size n/k).
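
One way to compare the two models is an ordinary least-squares fit. This is a
minimal sketch using the normal equations; `least_squares` is a hypothetical
helper, and the data is synthetic (generated from `2n + 3√n + 1`), standing in
for real brute-force output.

```python
from math import sqrt


def least_squares(features, ns, ys):
    """Hypothetical helper: fit y ~ sum(coef * f(n)).
    Returns (coefficients, residual sum of squares)."""
    X = [[f(n) for f in features] for n in ns]
    m = len(features)
    # Augmented normal equations [X^T X | X^T y].
    M = [[sum(row[i] * row[j] for row in X) for j in range(m)]
         + [sum(row[i] * y for row, y in zip(X, ys))] for i in range(m)]
    # Gauss-Jordan elimination with partial pivoting.
    for i in range(m):
        p = max(range(i, m), key=lambda r: abs(M[r][i]))
        M[i], M[p] = M[p], M[i]
        for r in range(m):
            if r != i:
                factor = M[r][i] / M[i][i]
                M[r] = [a - factor * b for a, b in zip(M[r], M[i])]
    coefs = [M[i][m] / M[i][i] for i in range(m)]
    rss = sum((y - sum(c * x for c, x in zip(coefs, row))) ** 2
              for row, y in zip(X, ys))
    return coefs, rss


LINEAR = [lambda n: n, lambda n: 1]           # an + b
WITH_SQRT = [lambda n: n, sqrt, lambda n: 1]  # an + b*sqrt(n) + c

ns = list(range(2, 9))
ys = [2 * n + 3 * sqrt(n) + 1 for n in ns]  # assumption: synthetic data
lin_coefs, lin_rss = least_squares(LINEAR, ns, ys)
sqrt_coefs, sqrt_rss = least_squares(WITH_SQRT, ns, ys)
print(lin_rss, sqrt_rss, sqrt_coefs)
```

Real brute-force values are integers, and rounding can mask a √n term over so
short a range, so treat the fit as a hint and check perfect-square n separately.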

## Avoid: storing specific answers here

This file is for construction _techniques_, not solutions. If you find yourself
writing "the answer to Problem X is Y," delete it.
