# Model Tier Defaults

Parameters scale with model capability. Budget is not the constraint. The real
constraints are diminishing returns (past a point, extra voters barely improve
the verdict) and the asymmetric noise floor (Haiku verifiers are individually
less reliable, so the right response is width, not depth).
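
A rough sketch of the diminishing-returns point, assuming independent voters, a
plain majority rule, and a made-up per-voter accuracy of 0.75. None of these
come from measurements, and `majority_correct` is a hypothetical helper.

```python
from math import comb


def majority_correct(n: int, p: float) -> float:
    """Probability that a strict majority of n independent voters is right.

    Hypothetical helper. Independence is an assumption.
    """
    return sum(
        comb(n, k) * p**k * (1 - p) ** (n - k) for k in range(n // 2 + 1, n + 1)
    )


P_RIGHT = 0.75  # assumed per-voter accuracy, for illustration only

for n in (1, 3, 5, 7):
    print(n, round(majority_correct(n, P_RIGHT), 3))
```

Each extra pair of voters adds less than the previous pair (roughly +0.094,
+0.053, +0.033 here). Verifiers drawn from the same model probably share blind
spots, which would tend to flatten the curve sooner.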

## Haiku

Width compensates for per-sample noise. Scaffolding is where the leverage is.

- **Parallel solvers**: 12 (wide fan: each individual solve is weaker, so cast
  a wider net)
- **Vote budget**: 7 verifiers, need 5-confirm / 3-refute (pigeonhole exit: stop
  once the outcome is decided)
- **Abstain threshold**: 3 consecutive revise cycles fail
- **Pattern sweep**: all 12 patterns. Haiku can follow a checklist, and the
  patterns are the scaffold.
- **Presentation pass**: yes, 3 drafts, comparator picks the cleanest. Haiku's
  raw output is rougher, so this matters MORE, not less.
- **Rationale**: The skill's value is highest where the base model is weakest.
  Give Haiku the full harness. The 3-refute threshold (higher than Sonnet's 2)
  accounts for Haiku verifiers being individually noisier: don't let 2 confused
  Haikus kill a correct proof.
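
The effect of the refute threshold can be sketched with a binomial tail,
assuming 7 independent verifiers that each wrongly refute a correct proof with
probability 0.2. That rate is invented for illustration, and `false_kill` is a
hypothetical helper.

```python
from math import comb


def false_kill(n: int, refute_needed: int, p: float) -> float:
    """Probability that at least refute_needed of n verifiers wrongly refute.

    Hypothetical helper. Assumes independent verifiers.
    """
    return sum(
        comb(n, k) * p**k * (1 - p) ** (n - k) for k in range(refute_needed, n + 1)
    )


P_FALSE_REFUTE = 0.2  # assumed noise rate, not a measured value

print(round(false_kill(7, 2, P_FALSE_REFUTE), 3))  # 0.423 at 2-refute
print(round(false_kill(7, 3, P_FALSE_REFUTE), 3))  # 0.148 at 3-refute
```

The trade-off runs the other way for flawed proofs: a higher refute threshold
also means more verifiers must spot a real hole before the proof is rejected.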

## Sonnet

Balanced: sits between Haiku's width and Opus's depth.

- **Parallel solvers**: 6
- **Vote budget**: 5 verifiers, need 4-confirm / 2-refute
- **Abstain threshold**: 3 consecutive revise cycles fail
- **Pattern sweep**: all 12
- **Presentation pass**: 2 drafts, comparator picks cleaner
- **Rationale**: 4-of-5 tolerates one flaky verifier. Two dissents are signal.
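
A minimal sketch of how the vote budget and abstain threshold might fit
together at Sonnet's defaults. It assumes votes arrive as booleans (`True` =
confirm) and that any cycle not confirmed counts as a failed revise cycle.
`tally` and `run_cycles` are hypothetical names.

```python
from collections.abc import Iterable


def tally(
    votes: Iterable[bool], confirm_needed: int = 4, refute_needed: int = 2
) -> tuple[str, int]:
    """Hypothetical helper: return (verdict, votes read), stopping early."""
    confirms = refutes = 0
    for vote in votes:
        if vote:
            confirms += 1
        else:
            refutes += 1
        if refutes >= refute_needed:
            return "refuted", confirms + refutes
        if confirms >= confirm_needed:
            return "confirmed", confirms + refutes
    return "undecided", confirms + refutes


def run_cycles(cycles: Iterable[Iterable[bool]], abstain_after: int = 3) -> str:
    """Hypothetical helper: accept, abstain, or ask for another revision."""
    failures = 0
    for votes in cycles:
        if tally(votes)[0] == "confirmed":
            return "accept"
        failures += 1  # assumption: not confirmed == failed cycle
        if failures >= abstain_after:
            return "abstain"
    return "revise"


print(tally([True, False, True, True, True]))  # ('confirmed', 5): one flake
print(tally([False, False, True, True, True]))  # ('refuted', 2): two dissents
print(run_cycles([[False, False]] * 3))  # abstain
```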

## Opus

Depth. Each sample is strong, so invest in making the adversarial pass harder.

- **Parallel solvers**: 4
- **Vote budget**: 5 general verifiers (4-confirm / 2-refute) PLUS one dedicated
  verifier per pattern in `verifier_patterns.md` (12 targeted attacks). Any
  pattern-specific HOLE FOUND counts toward refute.
- **Abstain threshold**: 5 consecutive revise cycles fail (trust the model to
  fix the proof eventually)
- **Pattern sweep**: all 12, each with its own dedicated agent
- **Presentation pass**: 3 drafts with different instructions ("most elegant,"
  "most elementary," "shortest"), comparator picks the best. Strong models can
  genuinely produce different _styles_ of proof.
- **Rationale**: Opus can execute the deep patterns (#19 base-vs-derived, #22
  mean-first) that need real mathematical judgment. The 12 dedicated pattern
  passes are where the model's capability is best spent: they turn "be
  skeptical" into "check THIS specific thing."
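
One way the two verifier pools could be combined: the 4-confirm count comes
from the general verifiers, and any pattern-specific HOLE FOUND counts toward
refute. `opus_verdict` is a hypothetical name.

```python
def opus_verdict(general: list[bool], pattern_holes: list[bool]) -> str:
    """Hypothetical helper.

    general: True = confirm, False = refute (up to 5 votes).
    pattern_holes: True = that pattern verifier reported HOLE FOUND.
    """
    # Each HOLE FOUND counts toward the same 2-refute threshold.
    refutes = general.count(False) + pattern_holes.count(True)
    if refutes >= 2:
        return "refuted"
    # 4-confirm is counted over the general verifiers.
    return "confirmed" if general.count(True) >= 4 else "pending"


one_hole = [True] + [False] * 11
print(opus_verdict([True] * 5, [False] * 12))  # confirmed
print(opus_verdict([True] * 4 + [False], one_hole))  # refuted
```

Under this reading a single HOLE FOUND is one refute vote, not a veto: five
general confirms plus one hole still confirms.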

## On the pigeonhole exit

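Kept at all tiers, not because of cost, but because once
`inflight >= confirm_needed + refute_needed - 1`, the votes already in flight
must reach one of the two thresholds however they land. The largest undecided
split is `confirm_needed - 1` confirms plus `refute_needed - 1` refutes, one
vote short of that bound. Votes not yet launched are not needed for the
decision, so launching them anyway is pure latency.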
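
A small sketch of the launch check, plus a brute-force test of the bound. It
assumes `confirm_needed` and `refute_needed` mean votes _still_ needed after
subtracting those already returned. Both function names are hypothetical.

```python
from itertools import product


def should_launch(inflight: int, confirm_needed: int, refute_needed: int) -> bool:
    """Hypothetical helper: is another verifier needed to force a verdict?"""
    if confirm_needed <= 0 or refute_needed <= 0:
        return False  # a threshold has already been reached
    return inflight < confirm_needed + refute_needed - 1


def always_decided(n: int, confirm_needed: int, refute_needed: int) -> bool:
    """Hypothetical helper: check every confirm/refute pattern of n votes."""
    return all(
        sum(votes) >= confirm_needed or n - sum(votes) >= refute_needed
        for votes in product((0, 1), repeat=n)
    )


print(always_decided(7, 5, 3))  # True: Haiku's 7 votes always settle it
print(always_decided(6, 5, 3))  # False: 4 confirms / 2 refutes is undecided

# Haiku after 2 confirms and 1 refute: still needs 3 confirms or 2 refutes.
print(should_launch(inflight=4, confirm_needed=3, refute_needed=2))  # False
```

The general vote budgets sit exactly on this bound: 5 + 3 - 1 = 7 for Haiku,
and 4 + 2 - 1 = 5 for Sonnet and Opus.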

## Identifying the tier

If the orchestrating session doesn't know which model it is, default to the
Sonnet configuration. A reasonable heuristic: ask the model to self-identify in
its first response and match the output against `haiku`/`sonnet`/`opus`.
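
A minimal sketch of that heuristic feeding a lookup of the per-tier numbers.
`TierConfig`, its field names, and `detect_tier` are hypothetical, and falling
back to Sonnet when more than one tier name appears is an assumption.

```python
import re
from dataclasses import dataclass


@dataclass(frozen=True)
class TierConfig:  # hypothetical container for the per-tier defaults
    solvers: int
    general_verifiers: int
    confirm_needed: int
    refute_needed: int
    pattern_verifiers: int  # dedicated per-pattern agents (Opus only)
    abstain_after: int
    drafts: int


TIERS = {
    "haiku": TierConfig(12, 7, 5, 3, 0, 3, 3),
    "sonnet": TierConfig(6, 5, 4, 2, 0, 3, 2),
    "opus": TierConfig(4, 5, 4, 2, 12, 5, 3),
}


def detect_tier(response: str) -> str:
    """Hypothetical helper: map a self-identification string to a tier."""
    # Word boundaries keep words like "octopus" from matching "opus".
    found = set(re.findall(r"\b(haiku|sonnet|opus)\b", response.lower()))
    # Assumption: several distinct matches are treated like no match.
    return found.pop() if len(found) == 1 else "sonnet"


print(detect_tier("I am Opus."))  # opus
print(detect_tier("I'm not sure which model I am."))  # sonnet
print(TIERS[detect_tier("Haiku here.")].solvers)  # 12
```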
