# Presentation Pass — Prompts and Templates

**Premise**: Aletheia's PDFs are beautiful; raw IMO output is not. The
difference is a _presentation pass_: after a proof is **verified correct**, a
fresh agent — one who didn't sweat through the discovery — finds the cleanest
way to say it. The discoverer is too attached to the scaffolding.

The Erdős paper even criticizes Aletheia's _own_ output: _"somewhat overkill;
any f whose inverse is at most [X] would suffice, no need to take the double
exponential."_ The presentation pass is where overkill goes to die.

---

## 1. The Presentation Pass Prompt

Give this prompt to a **fresh subagent** along with the verified proof. The
agent must not have the discovery context; that's the point.

> You are given a **verified, correct proof**. Your job is not to check it — it
> is correct. Your job is to find the **cleanest presentation**. The order it
> was discovered in is almost never the order it should be read in.
>
> Work through these questions in order:
>
> **Hindsight shortcuts.** Now that you know the answer, is there a 3-line
> argument? The discoverer built machinery to _find_ the key step; you already
> _have_ the key step. Can the machinery be discarded? (Classic: a long
> case-bash that, in hindsight, collapses once you spot the invariant.)
>
> **Overkill.** Is any bound stronger than needed? Any construction more general
> than the problem requires? If a double exponential works but a linear function
> also works, use the linear one — the reader will wonder what the double
> exponential is hiding. Match the strength of each tool to the strength of what
> it's proving.
>
> **What to cut.** Which steps _verify_ without _illuminating_? Discovery leaves
> a debris field: sanity checks, dead ends backed out of, "note that X (we won't
> use this)". Delete them. If a paragraph can be removed and the proof still
> compiles in the reader's head, remove it.
>
> **Lemma granularity.** Inline a lemma if it's used once and the proof is ≤3
> lines. Keep it standalone if it's used twice, or if its _statement alone_
> clarifies the structure (even with a 1-line proof). Name standalone lemmas
> descriptively — "Combinatorial dimension bound", not "Lemma 2".
>
> **Order.** Lead with the main statement. Then the one idea that makes it work.
> Then the details. Isolate the one genuinely clever step — there's almost
> always exactly one — and let everything else be obviously routine _by
> contrast_.
>
> **Step names.** Number steps _and_ name them: "**Step 3: Fourier inversion and
> translation invariance.**" The name is a promise to the reader about what this
> block accomplishes. Signpost reductions explicitly: "We are reduced to showing
> that…"
>
> Output clean LaTeX using the template below. Aim for: a strong grad student
> could reconstruct every suppressed detail, a professor could skim the step
> names alone and nod.
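
A minimal sketch of the **Hindsight shortcuts** and **Overkill** questions in
action. Both claims are toy problems assumed for illustration, not taken from
the Aletheia samples, and this block is not part of the prompt.

```latex
\documentclass{article}
\usepackage{amsmath, amssymb, amsthm}
\newtheorem{claim}{Claim}

\begin{document}

% Hypothetical toy problem 1: a case-bash that collapses in hindsight.
\begin{claim}
For every integer $n$, $6 \mid n^3 - n$.
\end{claim}

% Before: correct, but six cases that verify without illuminating.
\begin{proof}[Discovery version]
The residue of $n^3 - n$ modulo $6$ depends only on $n \bmod 6$. For
$n = 0, 1, 2, 3, 4, 5$ we get $n^3 - n = 0, 0, 6, 24, 60, 120$, and each
value is divisible by $6$.
\end{proof}

% After: the factorization is the one idea; the cases disappear.
\begin{proof}[Hindsight version]
Factor $n^3 - n = (n-1)\,n\,(n+1)$. Among three consecutive integers, at
least one is even and one is divisible by $3$, so $6$ divides the product.
\end{proof}

% Hypothetical toy problem 2: an overkill witness.
\begin{claim}
For every integer $M \ge 0$ there is an integer $n$ with $n^2 - n > M$.
\end{claim}

% The witness n = 2^{2^M} also works, but a linear one is enough.
\begin{proof}
Take $n = M + 2$. Then $n^2 - n = (M+2)(M+1) \ge 2(M+1) > M$.
\end{proof}

\end{document}
```

Only the hindsight version of the first proof would survive the pass: it says
_why_ the claim holds, while the residue check only says _that_ it holds.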

---

## 2. LaTeX Output Template

Minimal preamble — Aletheia's environments, none of its ornament. No
`tcolorbox`, no custom colors.

```latex
\documentclass[11pt]{article}
\usepackage[margin=1.25in]{geometry}
\usepackage{amsmath, amssymb, amsthm, mathtools}
\usepackage[shortlabels]{enumitem}
\usepackage{hyperref}

\theoremstyle{plain}
\newtheorem{theorem}{Theorem}
\newtheorem{lemma}{Lemma}
\newtheorem{claim}{Claim}
\newtheorem{proposition}[theorem]{Proposition}

\theoremstyle{definition}
\newtheorem{definition}[theorem]{Definition}
\newtheorem*{remark}{Remark}

\begin{document}

\section*{Problem}
% Restate the problem exactly. No paraphrase.

\section*{Solution}

\begin{theorem}
% State what you will prove, in full. If the answer is "yes" or "no"
% or a specific value, state it here so the reader isn't kept in suspense.
\end{theorem}

% If a lemma is reused or structurally load-bearing, state it before
% the main proof. One-shot verifications get inlined below.
% \begin{lemma}\label{lem:key}
%   ...
% \end{lemma}
% \begin{proof} ... \end{proof}

\begin{proof}[Proof of Theorem]
\textbf{Step 1: [Descriptive name — what this step accomplishes].}
% e.g. "Reduction to the compact case." / "The key invariant."

% Display important equations; inline routine ones.
% End a reduction step with: "We are reduced to showing that ..."

\textbf{Step 2: [Name].}
% ...

\textbf{Step $n$: Conclusion.}
% One or two sentences. Make the contradiction / induction close / final
% computation land visibly.
\end{proof}

\end{document}
```
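
One way the template might look once filled in, with the preamble trimmed to
what this example uses. The blackboard problem and the symbols $S$, $S'$ are
assumptions chosen for illustration; the point is the named steps and the
signposted reduction.

```latex
\documentclass[11pt]{article}
\usepackage{amsmath, amssymb, amsthm}
\newtheorem{theorem}{Theorem}

\begin{document}

% Hypothetical toy problem, used only to exercise the template.
\section*{Problem}
The numbers $1, 2, \dots, 10$ are written on a board. A move erases two
numbers $a, b$ and writes $|a - b|$. Can the last remaining number be even?

\section*{Solution}

% The answer is stated up front.
\begin{theorem}
No: the last remaining number is always odd.
\end{theorem}

\begin{proof}[Proof of Theorem]
\textbf{Step 1: Reduction to the parity of the sum.}
Let $S$ be the sum of the numbers on the board. Initially $S = 55$, which is
odd, and after nine moves $S$ equals the single remaining number. We are
reduced to showing that every move preserves the parity of $S$.

% The one clever step, with its key equation displayed.
\textbf{Step 2: The parity invariant.}
If a move replaces $a, b$ by $|a - b|$ and the new sum is $S'$, then
\[
  S - S' = a + b - |a - b| = 2\min(a, b),
\]
which is even.

\textbf{Step 3: Conclusion.}
The sum starts odd and stays odd, so the last number is odd.
\end{proof}

\end{document}
```

The invariant is used once and proved in one line, so it stays inline as a step
rather than becoming a lemma.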

**Style conventions lifted from the Aletheia samples:**

- Display math for the equation a step _produces_; inline math for the algebra
  getting there.
- Cite precisely when invoking a named result:
  _(Jacquet–Piatetski-Shapiro–Shalika, 1981)_ — not "by a well-known theorem".
- In contradiction proofs: state the false assumption plainly ("Suppose, for
  contradiction, that…"), and flag the collision plainly ("We are led to the
  contradiction $0 > 0$.").
- Integer bounds earn the ceiling: if $d \ge n/k$ and $d \in \mathbb{Z}$, write
  $d \ge \lceil n/k \rceil$. Free sharpness.
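
A small sketch combining three of these conventions: a plainly stated false
assumption, a displayed collision, and the free ceiling. The pigeonhole setting
and the symbols $n_i$ are assumed for illustration.

```latex
\documentclass{article}
\usepackage{amsmath, amssymb, amsthm}
\newtheorem{lemma}{Lemma}

\begin{document}

% Hypothetical example: n objects, k boxes, box i holds n_i objects.
\begin{lemma}[Pigeonhole bound]
Place $n$ objects into $k \ge 1$ boxes, and let $d$ be the largest number of
objects in any one box. Then $d \ge \lceil n/k \rceil$.
\end{lemma}

\begin{proof}
% State the false assumption plainly.
Suppose, for contradiction, that $d < n/k$. Box $i$ holds $n_i \le d$
objects, so
% Display the line this step produces.
\[
  n = \sum_{i=1}^{k} n_i \le kd < n.
\]
We are led to the contradiction $n < n$. Hence $d \ge n/k$, and since
% Integrality upgrades the bound at no cost.
$d \in \mathbb{Z}$, in fact $d \ge \lceil n/k \rceil$.
\end{proof}

\end{document}
```

For $n = 10$ and $k = 3$, the ceiling turns $d \ge 10/3$ into $d \ge 4$.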

---

## 3. Anti-Patterns to Catch

The presentation agent should flag and fix these:

- **Discovery-order exposition.** "First I tried X, which led me to notice Y…" —
  the reader doesn't care. State Y.
- **Overkill constructions.** The tell: the bound you prove is parametrically
  stronger than what the next line consumes. Weaken it until it matches what is
  actually used.
- **Proof by intimidation.** _"It is trivial to see that…"_, _"Obviously…"_, _"A
  standard argument shows…"_ — if it's trivial, one sentence suffices. Write the
  sentence.
- **Unnecessary generality.** Proving the claim for all $n$ when the problem
  asks only about $n=3$ and the general case adds no insight, only indices.
- **Orphan lemmas.** Stated, proved, cited once, three lines long. Inline them.
- **Unlabeled case splits.** Five cases, no indication of why five or what
  distinguishes them. Name the cases; say upfront which one carries the content.
- **Missing signposts.** A page of computation with no "we are reduced to" / "it
  suffices to show" markers. The reader shouldn't have to reverse-engineer your
  strategy.
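
A minimal before/after sketch for **Proof by intimidation** and **Unlabeled case
splits**. The claim about squares modulo $8$ is a toy problem assumed for
illustration.

```latex
\documentclass{article}
\usepackage{amsmath, amssymb, amsthm}
\newtheorem*{claim}{Claim}

\begin{document}

% Hypothetical toy problem, chosen only for illustration.
\begin{claim}
For every integer $n$, $n^2 \equiv 0$, $1$, or $4 \pmod 8$.
\end{claim}

% Before: unnamed cases, and "obviously" stands in for the argument.
\begin{proof}[Before]
If $n = 2m$, this is trivial. If $n = 2m + 1$, obviously
$n^2 \equiv 1 \pmod 8$.
\end{proof}

% After: the split is explained, the cases are named, and each
% "trivial" step is replaced by the sentence that proves it.
\begin{proof}[After]
We split on the parity of $n$; the odd case carries the content.

\textbf{Case 1: $n$ even.} Write $n = 2m$, so $n^2 = 4m^2$. This is
$0 \pmod 8$ when $m$ is even and $4 \pmod 8$ when $m$ is odd.

\textbf{Case 2: $n$ odd.} Write $n = 2m + 1$, so $n^2 = 4m(m+1) + 1$. One of
$m$, $m + 1$ is even, so $8 \mid 4m(m+1)$ and $n^2 \equiv 1 \pmod 8$.
\end{proof}

\end{document}
```

The fix costs one sentence per case, and the reader knows in advance which case
to slow down for.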
