# Solver Heuristics (Pólya + Olympiad Practice)

For solver subagents. These are the moves to try when the direct approach
stalls.

## Pólya's core moves (from "How to Solve It")

**Have you seen a related problem?** Not the same problem, but one with the same
UNKNOWN or the same STRUCTURE. For example, a problem about covering points with
lines can have the same shape as one about covering lattice points with
arithmetic progressions.

**Specialize.** If you can't solve the given problem, solve n=3, n=4, n=5 by
hand. The pattern often suggests the proof. (But test past the first nontrivial
case: n≤3 may be degenerate.)
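
A minimal sketch of why early cases can mislead, using an illustrative problem:
join n points on a circle by all chords (no three meeting at an interior point)
and count the regions. The helper names are hypothetical.

```python
from math import comb


def regions(n: int) -> int:
    """Illustrative problem: regions of a disc cut by all chords on n points."""
    # Known closed form: 1 + number of chords + number of crossings.
    return 1 + comb(n, 2) + comb(n, 4)


def first_mismatch(guess, truth, limit: int):
    """Hypothetical helper: first n in 1..limit where the two differ, or None."""
    return next((n for n in range(1, limit + 1) if guess(n) != truth(n)), None)


print([regions(n) for n in range(1, 7)])  # [1, 2, 4, 8, 16, 31]
print(first_mismatch(lambda n: 2 ** (n - 1), regions, 10))  # 6
```

The guess 2^(n−1) survives five cases and fails at n=6.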

**Generalize (inventor's paradox).** The more ambitious problem sometimes has
MORE structure and is easier. "Prove for all primes" might be harder than "prove
for all integers" if the integer case has a clean induction.
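
A small worked sketch (the sum S_n is an illustrative choice). The claim S_n < 2
for S_n = 1 + 1/2² + … + 1/n² does not induct, because S_n keeps growing. The
stronger claim S_n ≤ 2 − 1/n does, with equality at n=1:

$$
S_{n+1} \le 2 - \frac{1}{n} + \frac{1}{(n+1)^2}
\le 2 - \frac{1}{n} + \frac{1}{n(n+1)}
= 2 - \frac{1}{n+1}
$$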

**Drop a condition.** What happens if you relax one hypothesis? Does the result
become false? Where does it break? That WHERE is often the key step: the point
where the condition is load-bearing.
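
One way to try this by machine, assuming Fermat's little theorem (aⁿ ≡ a mod n
for prime n) as the illustrative statement and dropping "n is prime". The helper
names and the search bound 600 are arbitrary choices.

```python
from math import isqrt


def is_prime(n: int) -> bool:
    """Hypothetical helper: trial division."""
    return n >= 2 and all(n % d for d in range(2, isqrt(n) + 1))


def fermat_holds(n: int) -> bool:
    """Hypothetical helper: does a^n = a (mod n) hold for every residue a?"""
    return all(pow(a, n, n) == a for a in range(n))


# Drop the hypothesis: test composite n below an arbitrary bound.
composites = [n for n in range(4, 600) if not is_prime(n)]
first_failure = next(n for n in composites if not fermat_holds(n))
survivors = [n for n in composites if fermat_holds(n)]
print(first_failure, survivors)  # 4 [561]
```

The failure at n=4 shows the hypothesis is load-bearing. The survivor 561 shows
primality is sufficient but not necessary.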

**Work backwards.** Start from what you want to prove. What would imply it? What
would imply THAT? If this chain meets something you can prove directly, you have
the proof (reversed).
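
A minimal sketch on two-variable AM-GM, assuming a, b ≥ 0. Every arrow must
point toward the goal (⇐), so that reading right to left gives the proof:

$$
\frac{a+b}{2} \ge \sqrt{ab}
\;\Longleftarrow\; a - 2\sqrt{ab} + b \ge 0
\;\Longleftarrow\; \left(\sqrt{a} - \sqrt{b}\right)^2 \ge 0
$$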

**Auxiliary element.** Introduce something not in the problem: a new variable, a
reflection, a well-chosen function. Olympiad geometry lives on this move
(auxiliary points and circles).
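
A sketch of the new-variable case on an illustrative palindromic quartic. Since
x=0 is not a root, divide by x² and introduce t = x + 1/x, so that x² + 1/x² =
t² − 2:

$$
x^4 + x^3 - 4x^2 + x + 1 = 0
\iff t^2 + t - 6 = 0
\iff t \in \{2, -3\}
$$

Each value of t leaves only the quadratic x² − tx + 1 = 0.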

## Olympiad-specific moves

**Find the invariant.** If there's a process (game, transformation, iteration),
what quantity is preserved? Try parity, a sum, or a product modulo some m.
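
A minimal sketch on an illustrative process: write 1..n on a board and
repeatedly replace two numbers a, b by |a − b|. Since |a − b| ≡ a + b (mod 2),
the parity of the sum should be preserved. The helper `finals` is hypothetical.

```python
from functools import lru_cache
from itertools import combinations


@lru_cache(maxsize=None)
def finals(board: tuple) -> frozenset:
    """Hypothetical helper: every last number reachable from a sorted board."""
    if len(board) == 1:
        return frozenset(board)
    reachable = set()
    for i, j in combinations(range(len(board)), 2):
        rest = [x for k, x in enumerate(board) if k not in (i, j)]
        # Sort so that equivalent boards share one cache entry.
        reachable |= finals(tuple(sorted(rest + [abs(board[i] - board[j])])))
    return frozenset(reachable)


# The starting sum 1 + 2 + 3 = 6 is even, so every outcome is even.
print(sorted(finals((1, 2, 3))))  # [0, 2]
```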

**Find the extremal.** Take the LARGEST, or SMALLEST, or LEFTMOST object.
Extremal choices often have extra properties that generic choices don't.
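
A short sketch on an illustrative problem: real numbers a_1, …, a_n sit around a
circle and each is the average of its two neighbors. Take the LARGEST, M = a_k:

$$
M = a_k = \frac{a_{k-1} + a_{k+1}}{2} \le \frac{M + M}{2} = M
\;\Longrightarrow\; a_{k-1} = a_{k+1} = M
$$

Repeating around the circle forces all the numbers to be equal.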

**Double count.** Count the same thing two ways. Incidences, edges, sums over
pairs.
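
A minimal sketch, using an illustrative object: pairs (committee, chair) drawn
from n people. The left side picks a committee of size k and then its chair. The
right side picks the chair and then any subset of the other n − 1 people:

$$
\sum_{k=1}^{n} k \binom{n}{k} = n \cdot 2^{\,n-1}
$$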

**Coloring / parity.** Can you 2-color the objects so the claim becomes a parity
statement?
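
A sketch on an illustrative case, the 8×8 board with two opposite corners
removed. Each domino covers one cell of each color, so unequal counts rule out a
tiling. The helper name is hypothetical.

```python
from collections import Counter


def color_counts(n: int, removed: set) -> Counter:
    """Hypothetical helper: count remaining cells by checkerboard color."""
    return Counter(
        (r + c) % 2
        for r in range(n)
        for c in range(n)
        if (r, c) not in removed
    )


# Opposite corners share a color, so the counts become unbalanced.
counts = color_counts(8, {(0, 0), (7, 7)})
print(counts[0], counts[1])  # 30 32
```

Equal counts are necessary for a tiling, so this check alone can only prove
impossibility.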

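**Smoothing / adjusting.** For inequalities: if you move two variables closer
together (or further apart) while keeping the constraint fixed, does the
expression increase or decrease? If it always moves one way, look for the
extremum where the variables are equal (or on the boundary).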
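
A minimal sketch, assuming the goal is to maximize a product of positive numbers
with fixed sum. For x < y and a step 0 < ε < y − x:

$$
(x + \varepsilon)(y - \varepsilon) - xy = \varepsilon\,(y - x - \varepsilon) > 0
$$

So no point with two unequal variables is a maximum. You still need to know a
maximum exists (here, by compactness of the closed region where all variables
are ≥ 0).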

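**Symmetry → WLOG.** If the problem is symmetric in x,y,z, you can assume x≤y≤z,
but only if the hypotheses AND the conclusion are unchanged by every
permutation. Cyclic symmetry only lets you choose which variable is smallest (or
largest).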
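
A sketch of the failure mode, with an illustrative expression f that is cyclic
but not symmetric. Assuming an order "proves" f ≥ 0, which is false:

$$
f(x,y,z) = (x-y)(y-z)(z-x), \qquad
x \le y \le z \Rightarrow f \ge 0, \qquad
f(3,2,1) = (1)(1)(-2) = -2
$$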

## Geometry-specific moves

The standard approaches (induction, invariants, extremal) are often a poor fit
for olympiad geometry. Use these instead:

**Coordinate bash.** Place the configuration in coordinates. Choose them to kill
degrees of freedom (origin at a center, axis along a line). Grind out the
algebra. Ugly but reliable.
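
A minimal sketch showing that the altitudes concur, under an illustrative
placement: BC on the x-axis and the altitude from A on the y-axis, so A=(0,a),
B=(b,0), C=(c,0) with a ≠ 0. For H=(0,h) on that altitude:

$$
\vec{BH} \cdot \vec{AC} = (-b, h) \cdot (c, -a) = -bc - ah = 0
\iff h = -\frac{bc}{a}
$$

The value of h is symmetric in b and c, so the altitude from C passes through
the same H.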

**Auxiliary point.** Introduce a point not in the problem: a reflection, a
second intersection, the point where two lines "should" meet. Finding the right
extra point is often the key step.
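
A sketch of the reflection case on an illustrative problem: A and B lie on the
same side of a line ℓ, and P on ℓ should minimize AP + PB. Let B′ be the
reflection of B in ℓ, so PB = PB′:

$$
AP + PB = AP + PB' \ge AB'
$$

Equality holds exactly when P is the point where segment AB′ crosses ℓ.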

**Power of a point.** For any point P and circle ω, PA·PB is the same for every
line through P meeting ω at A, B. Use it to turn circle conditions into
equalities between products (and hence ratios) of lengths.
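
A short derivation sketch. The symbols are introduced here: O and R are the
center and radius of ω, u is a unit vector along the line, and t₁, t₂ are the
signed distances from P to A and B.

$$
|P + tu - O|^2 = R^2
\iff t^2 + 2t\,u \cdot (P - O) + \left(OP^2 - R^2\right) = 0
\;\Longrightarrow\; t_1 t_2 = OP^2 - R^2
$$

The product does not depend on u. It is negative exactly when P is inside ω.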

**Spiral similarity / rotation.** Two directly similar triangles are related by
a spiral similarity (rotation + scaling about a fixed point), unless one is a
translate of the other. Find that point: it often lies on a circle you already
have.
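
A minimal sketch for locating the center numerically, assuming points are
complex numbers and the map sends a→c and b→d. Solving (c−z)/(a−z) = (d−z)/(b−z)
gives z = (ad−bc)/(a+d−b−c). The helper name and tolerance are hypothetical.

```python
def spiral_center(a: complex, b: complex, c: complex, d: complex) -> complex:
    """Hypothetical helper: fixed point of the similarity a -> c, b -> d."""
    denom = a + d - b - c
    if abs(denom) < 1e-12:  # arbitrary tolerance
        # c - a == d - b means the map is a translation (or the identity).
        raise ValueError("translation: no unique center")
    return (a * d - b * c) / denom


# A 90-degree rotation about 1+1j sends 0 -> 2 and 2 -> 2+2j.
center = spiral_center(0, 2, 2, 2 + 2j)
print(center)
```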

**Inversion.** When there are many circles or tangencies, invert about a
well-chosen center. Circles through the center become lines, circles tangent at
the center become parallel lines, and tangencies elsewhere are preserved.
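
A sketch of why circles through the center become lines, assuming inversion
about the origin with radius k and a circle with center c through the origin
(equation |P|² = 2c·P). Substitute P = k²P′/|P′|²:

$$
\frac{k^4}{|P'|^2} = \frac{2k^2\, c \cdot P'}{|P'|^2}
\iff c \cdot P' = \frac{k^2}{2}
$$

The image is a line perpendicular to c.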

**Angle chase.** In a cyclic quadrilateral, inscribed angles on the same arc are
equal. The angle between a tangent and a chord equals the inscribed angle in the
alternate segment. Chase these equalities around the figure.
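
A short illustrative chase, assuming an acute triangle ABC with altitudes AD,
BE, CF meeting at H. Right angles make BDHF and CDHE cyclic, so:

$$
\angle FDH = \angle FBH = 90^\circ - \angle A = \angle ECH = \angle EDH
$$

Hence DH bisects ∠FDE, and by the same argument H is the incenter of DEF.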

## Geometry-specific moves for circles and triangle centers

The standard approaches (invariant, extremal, induction) don't fit problems
about circles, circumcenters, and orthocenters. Those need:

**Coordinate bash.** Place one point at the origin and another on the x-axis.
Compute everything explicitly. The algebra is heavy but mechanical. For two
circles with centers M, N and radii r, R, set M=(0,0) and N=(d,0). The
intersection points then have x-coordinate (r²+d²−R²)/(2d), and everything
follows.
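
A minimal sketch of that setup in exact arithmetic, assuming integer r, R, d
with d > 0. The formula comes from subtracting x²+y²=r² and (x−d)²+y²=R². The
helper name is hypothetical.

```python
from fractions import Fraction


def intersection(r: int, R: int, d: int):
    """Hypothetical helper: return (x, y^2) for centers (0,0) and (d,0)."""
    x = Fraction(r * r + d * d - R * R, 2 * d)
    # y^2 < 0: no intersection; y^2 == 0: tangent; y^2 > 0: two points.
    return x, r * r - x * x


x, y_sq = intersection(3, 4, 5)
print(x, y_sq)  # 9/5 144/25
```

Returning y² instead of y keeps every value rational.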

**Auxiliary point.** Introduce a point not in the problem: a reflection, the
foot of a perpendicular, a second intersection. Olympiad geometry lives on
finding the right extra point.

**Power of a point.** For a point P and circle Γ, PA·PB is constant over all
lines through P meeting Γ at A, B. This converts circle conditions into products
of lengths.

**Inversion.** Circles through the center become lines. Sometimes the inverted
problem is trivial.
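
Ptolemy's inequality is one illustrative case. Invert about A with radius k
(introduced here), use X′Y′ = k²·XY/(AX·AY), and apply the triangle inequality
B′D′ ≤ B′C′ + C′D′:

$$
\frac{BD}{AB \cdot AD} \le \frac{BC}{AB \cdot AC} + \frac{CD}{AC \cdot AD}
\iff AC \cdot BD \le AD \cdot BC + AB \cdot CD
$$

If ABCD is cyclic in that order, then C′ lies on segment B′D′ and equality
holds.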

**Angle chasing / cyclic quads.** The vertices of a convex quadrilateral are
concyclic iff its opposite angles sum to π (vertex order matters). Chase angles
until enough equalities force concyclicity.
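
A numeric sanity-check sketch, assuming four distinct points given as complex
numbers. The cross-ratio test is a swapped-in alternative to the angle sum that
does not depend on vertex order. Helper names and tolerance are hypothetical.

```python
from cmath import phase
from math import degrees


def angle(p: complex, v: complex, q: complex) -> float:
    """Hypothetical helper: undirected angle p-v-q in degrees."""
    return degrees(abs(phase((p - v) / (q - v))))


def opposite_sum(a, b, c, d) -> float:
    """Hypothetical helper: angle at b plus angle at d of quadrilateral abcd."""
    return angle(a, b, c) + angle(c, d, a)


def on_circle_or_line(a, b, c, d, tol: float = 1e-9) -> bool:
    """Hypothetical helper: real cross-ratio iff concyclic or collinear."""
    return abs(((a - c) * (b - d) / ((a - d) * (b - c))).imag) < tol


# The same four concyclic points, in convex order and in crossed order.
print(round(opposite_sum(1, 1j, -1, -1j)))  # 180
print(round(opposite_sum(1, 1j, -1j, -1)))  # 90
print(on_circle_or_line(1, 1j, -1j, -1))  # True
```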

## Recurrence-specific trap

For recurrences like b\_{n+1} = P(b_n) where P is polynomial degree ≥ 2: **b_n
grows doubly-exponentially**. You cannot compute b_30 exactly — it has trillions
of digits. Work in ℤ/2^m (or ℤ/p^m) from the start. Prove b_n ≡ r_n (mod 2^m) by
induction on n, NOT by computing b_n.
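
A minimal sketch, assuming the illustrative choices P(x) = x² + x + 1, b_0 = 1,
and m = 4. Reducing at every step is valid because P has integer coefficients.
The helper name is hypothetical.

```python
def residues(b0: int, modulus: int, count: int) -> list:
    """Hypothetical helper: b_0 .. b_{count-1} reduced mod `modulus`."""
    out, b = [], b0 % modulus
    for _ in range(count):
        out.append(b)
        # Assumed P(x) = x^2 + x + 1, reduced immediately to stay small.
        b = (b * b + b + 1) % modulus
    return out


r = residues(1, 2**4, 31)
print(r[:9])  # [1, 3, 13, 7, 9, 11, 5, 15, 1]
print(r[30])  # 5
```

The residues here repeat with period 8, which supplies the r_n for the induction.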

## When the answer involves √n or log n

These answers often come from a structure that is NOT the obvious/symmetric one.
The diagonal, the identity, or the "natural" choice frequently gives the WORST
case, not the best, because it clusters the constraints in a way that prevents
large substructures.

**For pure-reasoning solvers**: Before claiming the symmetric choice is optimal,
ask "what if I deliberately break the symmetry?" For grid/covering problems:
what if the gaps are SPREAD OUT instead of clustered? For sequences: what if the
extremal sequence is NOT constant or linear?
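
An illustrative sketch: choose a permutation of 1..n, with n = k², to minimize
the length L of its longest monotone subsequence. Compare the identity with k
rising blocks of k falling entries (shown for k=3):

$$
L(1,2,3,4,5,6,7,8,9) = 9 = n, \qquad
L(3,2,1,\;6,5,4,\;9,8,7) = 3 = \sqrt{n}
$$

An increasing subsequence takes at most one entry per block, and a decreasing
one stays inside a single block. Erdős–Szekeres gives L ≥ √n, so the blocks are
optimal and the identity is the worst case.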

**For deep-mode agents**: Brute-force n=3..8 before theorizing. If the formula
that fits is n+c√n instead of cn, the extremal structure likely has √n-sized
blocks.
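
A brute-force sketch on an illustrative quantity: the minimum, over permutations
of n elements, of longest increasing plus longest decreasing subsequence length.
The helper names are hypothetical.

```python
from bisect import bisect_left
from itertools import permutations
from math import ceil, sqrt


def lis(seq) -> int:
    """Hypothetical helper: longest increasing subsequence length."""
    tails = []  # tails[i] = smallest end of an increasing run of length i + 1
    for x in seq:
        i = bisect_left(tails, x)
        tails[i : i + 1] = [x]  # replace tails[i], or append at the end
    return len(tails)


def best(n: int) -> int:
    """Hypothetical helper: min of LIS + LDS (LDS is LIS of the reversal)."""
    return min(lis(p) + lis(p[::-1]) for p in permutations(range(n)))


data = [best(n) for n in range(3, 9)]
print(data)  # [4, 4, 5, 5, 6, 6]
print(data == [ceil(2 * sqrt(n)) for n in range(3, 9)])  # True
```

Six data points cannot settle the growth rate: the linear guess ⌊(n+5)/2⌋ fits
them too and first differs from ⌈2√n⌉ at n=9. Check a perfect square past the
brute-force range.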

## The Look Back phase (after you have a proof)

- **Can you check it?** Plug in small cases. Does n=3 give what your formula
  says?
- **Can you prove it differently?** A second proof verifies the first and is
  often shorter.
- **Is your bound tight?** If you proved ≤ N and claim the answer is exactly N,
  construct a case that attains N. If you can't, your bound might be loose.
- **What did you actually use?** If the proof never used some hypothesis, either
  the real theorem is stronger or a step is wrong.
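
The small-case and tightness checks can be sketched together, assuming an
illustrative claim: the largest subset of 1..n with no x + y = z (x = y allowed)
has size ⌈n/2⌉. The helper names and the bound 12 are arbitrary choices.

```python
from itertools import combinations


def is_sum_free(s: tuple) -> bool:
    """Hypothetical helper: no x + y in s, with x == y allowed."""
    members = set(s)
    return all(x + y not in members for x in s for y in s)


def largest_sum_free(n: int) -> tuple:
    """Hypothetical helper: search from the largest size down for a witness."""
    for size in range(n, 0, -1):
        for s in combinations(range(1, n + 1), size):
            if is_sum_free(s):
                return s
    return ()


# Compare the claimed formula with brute force, then inspect a witness.
ok = all(len(largest_sum_free(n)) == (n + 1) // 2 for n in range(1, 13))
print(ok, largest_sum_free(5))  # True (1, 3, 5)
```

Returning the witness instead of only its size exposes the extremal pattern
(here, the odd numbers).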
