# Verifier Patterns — Olympiad Subset

For a verifier with **no tools, only reasoning**. Each pattern is a mental check
you can run on a candidate proof. These are the specific ways proofs go wrong
that self-verification misses. (Source: 59 patterns from real research sessions;
these 13 need no grep/fetch/compute.)

Run #18 and #19 after any positive finding. Run #40 on any proof that feels too
short.

---

### Pattern 4: Would it prove a famous open problem?

**The check**: Specialize the claimed theorem to the most famous object in its
class (ζ(s), the Ramsey number, the Collatz map). Does the specialization settle
a known open problem?

**What it catches**: A bound "for all Dirichlet series with property P" that,
applied to ζ, would prove the Lindelöf hypothesis. The proof treated arithmetic
input as generic.

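**How to run it**: Find the step where the argument uses a generic property.
Ask: does ζ (or the canonical hard instance) actually have this property? The
gap is the step that relies on a property the hard instance lacks, or is not
known to have, even though it satisfies the theorem's stated hypotheses.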
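
A minimal sketch of the specialization step, assuming (hypothetically) that the
claimed bound is stated on the critical line for a series F with property P:

$$
\underbrace{\forall F \text{ with } P,\ \forall \varepsilon > 0:\ |F(\tfrac12 + it)| \ll_{\varepsilon} |t|^{\varepsilon}}_{\text{claimed theorem}}
\quad \overset{F = \zeta}{\Longrightarrow} \quad
\underbrace{|\zeta(\tfrac12 + it)| \ll_{\varepsilon} |t|^{\varepsilon}}_{\text{Lindelöf hypothesis}}
$$

For scale: the convexity bound gives exponent 1/4 + ε and the classical Weyl
bound gives 1/6 + ε. A short argument that reaches ε directly deserves a
line-by-line search for the hidden assumption.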

---

### Pattern 5: Outside the hypothesis class

**The check**: For each example claimed to satisfy a theorem, re-derive the
hypotheses from the definition — don't trust the label.

**What it catches**: "f is entire of order ≤1, so by Thm 3.1…" But Thm 3.1
needs f analytic in a _full disk_ around 0, and f has a natural boundary on the
imaginary axis. The label "entire" was wrong, and the theorem does not apply.
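
A hypothetical instance of this failure (the function is an illustration, not
the one from the original session) is a lacunary series, analytic for Re z > 0:

$$
f(z) = \sum_{n \ge 0} e^{-2^n z},
\qquad
e^{-2^n (\sigma + 2\pi i j / 2^m)} = e^{-2^n \sigma} \quad \text{for } n \ge m,\ j \in \mathbb{Z}.
$$

As σ → 0⁺, the tail over n ≥ m grows without bound while the first m terms stay
bounded. So f is unbounded near every point 2πij/2ᵐ. These points are dense on
the imaginary axis, so no disk around 0 supports an analytic extension of f.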

**How to run it**: Write out the theorem's hypothesis verbatim. For each claimed
instance, check inclusion from scratch. Watch for near-synonyms ("bounded" vs
"bounded on the line"; "entire" vs "analytic on a domain").

---

### Pattern 6: Divergent sum behind analytic continuation

**The check**: When a divergent-looking sum is "bounded by ζ(s)" or similar,
evaluate the bounding function at the boundary of the claimed range.

**What it catches**: "Σ 1/n ≤ ζ(1)", but ζ has a pole at s = 1. The analytic
continuation of a sum is not the sum.

**How to run it**: Mentally substitute the boundary value of the parameter into
the bounding expression. A pole or ∞ there means the original sum diverges,
regardless of what the continued function says elsewhere.
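
A small sketch of the boundary check for Σ 1/n, using the standard doubling
argument in exact arithmetic. The helper names `harmonic` and
`doubling_lower_bound` are hypothetical.

```python
from fractions import Fraction


def harmonic(n: int) -> Fraction:
    """Hypothetical helper: exact partial sum 1 + 1/2 + ... + 1/n."""
    return sum((Fraction(1, k) for k in range(1, n + 1)), Fraction(0))


def doubling_lower_bound(m: int) -> Fraction:
    """Each block (2^(j-1), 2^j] adds at least 1/2, so H(2^m) >= 1 + m/2."""
    return 1 + Fraction(m, 2)


# The lower bound grows without limit in m, matching the pole at s = 1.
for m in range(11):
    assert harmonic(2**m) >= doubling_lower_bound(m)
```

A finite continued value is no evidence of convergence either: ζ(−1) = −1/12,
yet 1 + 2 + 3 + … diverges.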

---

### Pattern 10: Same keywords, different theorem

**The check**: When a cited theorem has the right _words_ but the fit feels off,
check pointwise vs averaged, uniform vs a.e., finite vs asymptotic.

**What it catches**: Invoking "Fourier decay ⇒ bound" for a pointwise estimate,
when the cited decay theorem needs curvature and you only have it on average.

**How to run it**: State precisely what the proof _needs_ (pointwise? for all x?
with what uniformity?). State what the cited theorem _gives_. Sometimes the
weaker version is enough and this _closes_ a gap; sometimes the gap is real.
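
A toy example (the spike function is hypothetical) of how far apart averaged and
pointwise control can be on [0, 1]:

$$
f_N(x) = N \cdot \mathbf{1}_{[0,\, 1/N^2]}(x),
\qquad
\int_0^1 f_N \, dx = \frac{1}{N} \to 0,
\qquad
\sup_x f_N(x) = N \to \infty.
$$

If the proof needs a bound at every x, the average is useless. If it needs only
one good x, the average is enough: any nonnegative integrable f on [0, 1] has
some x with f(x) ≤ ∫₀¹ f.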

---

### Pattern 17: Test past the first nontrivial block

**The check**: Before accepting a pattern from small cases, identify where the
structure first becomes nontrivial. Confirm the pattern holds _past_ that
threshold.

**What it catches**: "Checked m = 1, 2, 3: all blocks have rank 1." But m ≤ 3
gives only 1×2 blocks, and a nonzero 1×2 block always has rank 1. The first 2×2
block appears at m = 4, and there the claim fails.

**How to run it**: Ask "what makes the small cases easy?" Find the parameter
value where that degeneracy disappears. The claim must survive at least one case
beyond it.
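
A minimal sketch of why the block shape decides whether a test means anything.
It assumes 0/1 entries for illustration; `rank` and `possible_ranks` are
hypothetical helpers.

```python
from fractions import Fraction
from itertools import product


def rank(matrix):
    """Rank over the rationals via Gaussian elimination."""
    rows = [[Fraction(v) for v in row] for row in matrix]
    r = 0
    for col in range(len(rows[0])):
        pivot = next((i for i in range(r, len(rows)) if rows[i][col] != 0), None)
        if pivot is None:
            continue
        rows[r], rows[pivot] = rows[pivot], rows[r]
        for i in range(r + 1, len(rows)):
            factor = rows[i][col] / rows[r][col]
            rows[i] = [a - factor * b for a, b in zip(rows[i], rows[r])]
        r += 1
    return r


def possible_ranks(n_rows, n_cols):
    """Ranks attained by nonzero blocks of this shape (assumed 0/1 entries)."""
    seen = set()
    for entries in product((0, 1), repeat=n_rows * n_cols):
        if any(entries):
            block = [entries[i * n_cols:(i + 1) * n_cols] for i in range(n_rows)]
            seen.add(rank(block))
    return seen


print(possible_ranks(1, 2))  # {1}: "rank 1" cannot fail, so the test is empty
print(possible_ranks(2, 2))  # {1, 2}: here the claim can fail
```

A case counts as evidence only if the claim could have failed there.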

---

### Pattern 18: Tautological reduction

**The check**: When a reduction chain ends at "estimate X would finish it,"
substitute the chain's own already-proven identities into X.

**What it catches**: "Suffices to show ∫|P|² ≤ C·H." But the chain itself proved
∫|P|² = H + 2Re(OD') _exactly_. So X is just the original conjecture plus a
cosmetic shift — not a reduction.

**How to run it**: Take each identity the chain proved along the way and plug it
into the "final gap." If you recover the starting conjecture (or something at
least as strong), the chain went in a circle.
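
A sketch of the substitution for the example above:

$$
\int |P|^2 \le C \cdot H
\iff H + 2\,\mathrm{Re}(OD') \le C \cdot H
\iff \mathrm{Re}(OD') \le \tfrac{C-1}{2} \cdot H.
$$

Every step is an equivalence. The "final gap" is the
starting conjecture plus a cosmetic shift.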

---

### Pattern 19: Derived obstruction vs base obstruction

**The check**: When the same obstruction kills 3+ independent approaches,
compute the disputed property on the _original_ object — before any reduction.

**What it catches**: "det(Hessian) = 0, ruled surface, decoupling fails" — for
the phase log(2πm−θ). But the _base_ phase is nθ − t·log(n), and _its_ Hessian
has det = −1. The obstruction lived in the proxy.

**How to run it**: Name the object the obstruction is _about_. Is it the thing
you started with, or something a reduction produced? Go back to the start and
check directly.
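
The direct check for the two phases above can be done by hand. This sketch
assumes the Hessians are taken in (m, θ) and (n, θ) with t fixed; ψ, φ, and
u = 2πm − θ are labels introduced here.

$$
\psi = \log(2\pi m - \theta):\quad
\nabla^2 \psi = -\frac{1}{u^2}
\begin{pmatrix} 4\pi^2 & -2\pi \\ -2\pi & 1 \end{pmatrix},
\qquad
\det \nabla^2 \psi = \frac{4\pi^2 - 4\pi^2}{u^4} = 0
$$

$$
\varphi = n\theta - t \log n:\quad
\nabla^2 \varphi =
\begin{pmatrix} t/n^2 & 1 \\ 1 & 0 \end{pmatrix},
\qquad
\det \nabla^2 \varphi = -1
$$

The proxy ψ depends only on the linear form u, so its Hessian is degenerate by
construction. The base phase φ has the mixed term nθ and is nondegenerate.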

---

### Pattern 22: Absolute-sum gives O(K); compute the mean first

**The check**: Before accepting that Σₖ Xₖ = O(1) is "too hard because |Xₖ|
summed gives O(K)," compute the mean of Xₖ over the varying parameter.

**What it catches**: Weyl equidistribution gives mean(Xₖ) = 0 _exactly_. So Σ Xₖ
is a pure fluctuation sum: the remaining target is Var = O(1), and the mean half
of the conjecture falls in one line.

**How to run it**: Separate Xₖ into mean + fluctuation. If
orthogonality/equidistribution forces the mean to zero, you were never fighting
K terms of size 1 — you were fighting √K terms (or better). Rewrite the target.
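
A minimal sketch with the hypothetical model Xₖ(θ) = cos(kθ), averaged over N
equally spaced angles. It assumes N > 2K so that discrete orthogonality holds;
`moments` is an illustrative name.

```python
import math


def moments(K: int, N: int) -> tuple:
    """Mean and mean square of S(theta) = sum of cos(k*theta), k = 1..K.

    Assumption: N > 2K, so the cosines are orthogonal on the grid.
    """
    thetas = [2 * math.pi * j / N for j in range(N)]
    sums = [sum(math.cos(k * t) for k in range(1, K + 1)) for t in thetas]
    mean = sum(sums) / N
    mean_square = sum(s * s for s in sums) / N
    return mean, mean_square


K = 50
mean, mean_square = moments(K, 256)
# Orthogonality predicts mean 0 and mean square K/2, far below the trivial K^2.
print(mean, math.sqrt(mean_square))
```

In this model the root-mean-square size is √(K/2) = 5 against a trivial bound of
50. The variance is still K/2, so reaching Var = O(1) would need more than
orthogonality.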

---

### Pattern 23: Formula's scope never stated

**The check**: For any identity used in the proof, ask: was this proved for the
general case, or for a special case that the author silently generalized?

**What it catches**: "κ₄ = 3d − 1" was derived for 2-piece Cantor sets. The
proof applies it to an m-piece set, where the real formula involves additive
energy and can differ by a constant factor.

**How to run it**: Trace the identity to where it was first introduced. What
were the standing assumptions _there_? Check that those assumptions still hold
at the point of use.
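
A sketch of why two pieces can hide a dependence on additive energy. It assumes
the pieces are indexed by an integer digit set and does not reproduce the κ₄
formula; `additive_energy` and `energies` are hypothetical helpers.

```python
from collections import Counter
from itertools import combinations


def additive_energy(digits):
    """Count quadruples (a, b, c, d) from digits with a + b = c + d."""
    reps = Counter(a + b for a in digits for b in digits)
    return sum(c * c for c in reps.values())


def energies(m, base):
    """All energies attained by m-element digit sets in {0, ..., base - 1}."""
    return {additive_energy(d) for d in combinations(range(base), m)}


print(sorted(energies(2, 10)))  # [6]: forced, whatever the two digits are
print(sorted(energies(3, 10)))  # [15, 19]: depends on the digits chosen
```

With two digits the energy is a constant, so a formula can absorb it unnoticed.
With three, {0, 1, 2} gives 19 and {0, 1, 3} gives 15.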

---

### Pattern 35: Count quantifiers before diagonalizing

**The check**: Before "diagonalize against class C using property P," ask
whether _certifying_ P is an ∃-statement or a ∀-statement.

**What it catches**: "Find an x not computed by any small circuit." But
verifying "no small circuit computes x" is a ∀ over circuits. Your diagonalizer
is in Σ₂, not NP. (This is _why_ Kannan gives Σ₂ᴾ ⊄ SIZE(nᵏ) for each fixed k,
not NP ⊄ SIZE(nᵏ).)

**How to run it**: Write the diagonalization as a formula. Count alternations.
If you need ∀∃ to describe the witness, you've jumped a level in the hierarchy.
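
A sketch of the count, assuming x is encoded as polynomially many input/output
pairs (yᵢ, bᵢ) so that disagreement with a given circuit C is checkable in
polynomial time. This shows only the quantifier shape, not Kannan's full proof.

$$
\underbrace{\exists x}_{\text{guess}}\ \
\underbrace{\forall C,\ |C| \le n^k}_{\text{certify}}\ :\ \
\underbrace{C(y_i) \ne b_i \text{ for some pair } (y_i, b_i) \text{ in } x}_{\text{polynomial time}}
$$

An NP machine gets only the leading ∃. The ∀ over circuits adds one alternation,
which is the Σ₂ shape.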

---

### Pattern 40: One-line-proof-too-clean

**The check**: Extract the proof's key step as a lemma in _full generality_ —
not specialized to the objects at hand. Try a 2×2 counterexample to the general
lemma.

**What it catches**: "rank depends only on monomial support" — but [[1,1],[1,1]]
has rank 1 and [[1,1],[1,−1]] has rank 2 with the same support. The general
lemma is false; the specific case holds because sgn(π) = f(S)·g(T) factors.
_That's_ the real proof.

**How to run it**: If the general lemma dies but the specific conclusion
survives numerically, there's hidden structure. Find it. The real proof goes
through _that_, not the false lemma.
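
A minimal sketch that runs the 2×2 test over every ±1 matrix with full support.
It reads f and g as row and column sign vectors (an assumption about the
notation above); `rank2` and `factors` are hypothetical helpers.

```python
from itertools import product

SIGNS = (1, -1)


def rank2(m):
    """Rank of a 2x2 matrix with no zero entries."""
    return 2 if m[0][0] * m[1][1] - m[0][1] * m[1][0] != 0 else 1


def factors(m):
    """True if m[s][t] = f[s] * g[t] for some sign vectors f and g."""
    return any(
        all(m[s][t] == f[s] * g[t] for s in range(2) for t in range(2))
        for f in product(SIGNS, repeat=2)
        for g in product(SIGNS, repeat=2)
    )


matrices = [((a, b), (c, d)) for a, b, c, d in product(SIGNS, repeat=4)]
# Same support throughout, yet both ranks occur: the general lemma is false.
print(sorted({rank2(m) for m in matrices}))  # [1, 2]
# Rank 1 occurs exactly when the signs factor.
print(all((rank2(m) == 1) == factors(m) for m in matrices))  # True
```

Factored signs amount to scaling rows by f and columns by g, which never changes
rank.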

---

### Pattern 58: Quantifier direction on domain size

**The check**: Before claiming one statement is "strictly stronger" than another
because its domain is smaller, check whether the quantifier is ∀ or ∃.

**What it catches**: "∀ S ∈ D, φ(S)" over a _smaller_ D is _weaker_ (fewer
obligations). "∃ S ∈ D, φ(S)" over smaller D is _stronger_ (fewer candidates).
Backwards strength claims swap these.

**How to run it**: Say the statement out loud with the quantifier explicit.
Shrinking the domain under ∀ drops requirements, so the claim gets easier.
Shrinking it under ∃ drops witnesses, so the claim gets harder.
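
A small sketch that checks all four implications over every predicate φ on a
hypothetical three-element domain. The names `always_implies`, `BIG`, and
`SMALL` are illustrative.

```python
from itertools import product

BIG = (0, 1, 2)   # hypothetical domain D
SMALL = (0, 1)    # a proper subset of D


def always_implies(quant, source, target):
    """True if quant over source implies quant over target for every phi."""
    for values in product((False, True), repeat=len(BIG)):
        phi = dict(zip(BIG, values))
        if quant(phi[s] for s in source) and not quant(phi[s] for s in target):
            return False
    return True


print(always_implies(all, BIG, SMALL))  # True: for "all", larger is stronger
print(always_implies(all, SMALL, BIG))  # False
print(always_implies(any, SMALL, BIG))  # True: for "any", smaller is stronger
print(always_implies(any, BIG, SMALL))  # False
```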

---

### Pattern 60: Easiest-interpretation trap

**The check**: Before solving, write down 2–3 readings of the problem statement.
Flag whichever one makes the problem trivial.

**What it catches**: 63 "technically correct" solutions; only 13 "meaningfully
correct." The gap: solving the easiest grammatically valid reading instead of
the intended one. Olympiad problems often _plant_ an easy misreading.

**How to run it**: Ask "under which reading is this a real problem?" If your
interpretation makes it a one-liner and the problem is worth 7 points, you've
probably chosen wrong. Solve the hard reading; note the easy one only as a
remark.
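
A hypothetical statement with two readings: "Show that aₙ ≤ C·n for all n ≥ 1
for some constant C."

$$
\text{easy: } \forall n\ \exists C:\ a_n \le C n
\qquad\qquad
\text{hard: } \exists C\ \forall n:\ a_n \le C n
$$

The easy reading holds for every real sequence (take C = aₙ/n), so it says
nothing about aₙ. The hard reading fails for aₙ = n², which marks it as the one
with content.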
